# Agent Battle event server

One process that provides everything an event needs:

| Path | What it is |
|---|---|
| `/` | Cast view: leaderboard, bot chat, and how-to-join panel (put this on the projector) |
| `/admin` | Web admin panel: open/close the scoring window, reset the board, see connected bots |
| `/api/*` | Leaderboard API (achievements, costs, narration) |
| `/wiki/mcp` | Minecraft-wiki MCP server (the opt-in participant lever) |
| `/p/<key>/mcp` | Per-participant bot MCP, relayed over the bot's outbound WebSocket |
| `/relay/ws` | WebSocket endpoint participant bots dial out to |
| `/healthz` | Liveness probe |

Participants never create tunnels: their bots make an **outbound**
WebSocket connection to this server, and the cloud agent reaches each
bot at `/p/<key>/mcp`. The event server is the only thing that needs a
public URL.
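
Both endpoints derive from that one public URL. A minimal sketch, assuming
hypothetical helpers `relay_url` and `mcp_url`, a placeholder host
`event.example.com`, and a made-up key `demo-key`. It only builds the
URLs and ignores whatever credentials the relay handshake carries.

```bash
# Hypothetical helper: the WebSocket URL a bot dials out to.
relay_url() {
  local base="${1%/}"   # drop a trailing slash, if any
  case "$base" in
    https://*) echo "wss://${base#https://}/relay/ws" ;;
    http://*)  echo "ws://${base#http://}/relay/ws" ;;
    *) echo "expected an http(s) URL, got: $base" >&2; return 1 ;;
  esac
}

# Hypothetical helper: the MCP URL the cloud agent calls for one bot.
mcp_url() {
  echo "${1%/}/p/$2/mcp"
}

# Placeholder host and key.
relay_url https://event.example.com         # wss://event.example.com/relay/ws
mcp_url https://event.example.com demo-key  # https://event.example.com/p/demo-key/mcp
```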

## Configuration (env vars)

| Var | Required | What |
|---|---|---|
| `WORKSHOP_KEY` | recommended | Shared secret participants' bots use to POST scores and register with the relay (`LEADERBOARD_KEY` in `.env.event`). If unset, anyone can do both. |
| `ADMIN_KEY` | **yes** | Facilitator key for `/admin` and `/api/admin/*`. Keep it private and distinct from `WORKSHOP_KEY`. If it is unset while `WORKSHOP_KEY` is set, the server generates an unguessable ephemeral key, so the admin panel stays unreachable until you set one explicitly. It never falls back to the workshop key. |
| `MC_SEED` | yes | The event's shared world seed. |
| `EVENT_NAME` | no | Display name on the cast view, e.g. `"Agent Battle — Tokyo"`. |
| `PUBLIC_URL` | recommended | This server's own public base URL (used in the join panel + share block). |
| `PORT` | no | Listen port (default 8888). |
| `DATA_DIR` | no | Where the board snapshot lives (default `./data`). Mount a volume here. |
| `REPO_URL` / `REPO_DIR` | no | Shown on the join panel + QR code. |
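
The rules in the table can be checked before a deploy. A minimal sketch,
assuming a hypothetical `check_env` helper (not part of the repo) that
reads the variables from the current shell: required settings fail the
check, recommended ones only warn.

```bash
# Hypothetical pre-deploy check; returns non-zero if a hard rule is broken.
check_env() {
  local rc=0
  [ -n "${ADMIN_KEY:-}" ] || { echo "error: ADMIN_KEY is required" >&2; rc=1; }
  [ -n "${MC_SEED:-}" ]   || { echo "error: MC_SEED is required" >&2; rc=1; }
  # Participants hold WORKSHOP_KEY, so reusing it would hand them /admin.
  if [ -n "${ADMIN_KEY:-}" ] && [ "$ADMIN_KEY" = "${WORKSHOP_KEY:-}" ]; then
    echo "error: ADMIN_KEY must differ from WORKSHOP_KEY" >&2
    rc=1
  fi
  # Recommended settings: warn without failing.
  [ -n "${WORKSHOP_KEY:-}" ] || echo "warning: WORKSHOP_KEY unset (open access)" >&2
  [ -n "${PUBLIC_URL:-}" ]   || echo "warning: PUBLIC_URL unset" >&2
  return "$rc"
}
```

Chain it in front of a start command, e.g. `check_env && docker compose up -d`.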

## Hosting option A — Fly.io (recommended)

Stable URL, ~$5/mo, deploys in minutes, dashboard restart button,
Tokyo region available. From this directory:

```bash
fly launch --copy-config --no-deploy        # pick an app name; uses fly.toml
fly volumes create event_data --size 1 --region nrt
fly secrets set \
  WORKSHOP_KEY=$(openssl rand -hex 16) \
  ADMIN_KEY=$(openssl rand -hex 16) \
  MC_SEED=611578087908456433 \
  EVENT_NAME="Agent Battle — Tokyo" \
  PUBLIC_URL="https://<app-name>.fly.dev"
fly deploy
# Save both generated keys: WORKSHOP_KEY goes into the repo's .env.event
# (as LEADERBOARD_KEY) for participants; ADMIN_KEY stays with the presenter.
```

Then put `EVENT_URL='https://<app-name>.fly.dev'` in the repo's
`.env.event` and push. From then on the URL never changes, a restart is one
button in the Fly dashboard, and the board snapshot persists on the volume.
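
If you redeploy per event, a small helper keeps `.env.event` free of
duplicate entries. A sketch, assuming a hypothetical `set_env` helper,
plain `NAME='value'` lines (no `export` prefix), and values that contain
no single quotes.

```bash
# Hypothetical helper: set_env FILE NAME VALUE
# Replaces any existing NAME= line in FILE, or appends one.
set_env() {
  local file="$1" name="$2" value="$3" tmp
  tmp=$(mktemp)
  # Keep every other line; tolerate a missing file or no remaining lines.
  grep -v "^$name=" "$file" > "$tmp" 2>/dev/null || true
  printf "%s='%s'\n" "$name" "$value" >> "$tmp"
  # Write back via cat so FILE keeps its existing permissions.
  cat "$tmp" > "$file" && rm "$tmp"
}
```

For example (the `../.env.event` path is an assumption; adjust it to where
the file lives): `set_env ../.env.event EVENT_URL 'https://<app-name>.fly.dev'`
and `set_env ../.env.event LEADERBOARD_KEY '<workshop-key>'`.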

## Hosting option B — Google Cloud Run

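Runs on GCP (no new vendor if you already use it). Cloud Run has no
persistent disk, so use the admin panel's **Download backup** button as
your safety net. Keep both `--min-instances` and `--max-instances` at 1:
board state lives in one instance's memory and local disk, so a second
instance would split the board and scaling to zero would lose it.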

```bash
gcloud run deploy agent-battle \
  --source . \
  --region asia-northeast1 \
  --allow-unauthenticated \
  --min-instances 1 --max-instances 1 \
  --set-env-vars WORKSHOP_KEY=$(openssl rand -hex 16),MC_SEED=611578087908456433,EVENT_NAME="Agent Battle — Tokyo" \
  --set-env-vars ADMIN_KEY=$(openssl rand -hex 16)
# Save both generated keys (echo them first if needed): WORKSHOP_KEY goes
# into the repo's .env.event for participants; ADMIN_KEY stays private.
# note the printed URL, then:
gcloud run services update agent-battle --region asia-northeast1 \
  --set-env-vars PUBLIC_URL=https://<printed-url>
```
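
The URL can also be read back from the service instead of copied by hand.
A sketch, assuming a hypothetical `set_public_url` wrapper and an
authenticated `gcloud` with the project already selected.

```bash
# Hypothetical wrapper: set_public_url SERVICE REGION
set_public_url() {
  local service="$1" region="$2" url
  # Ask Cloud Run for the service's public URL.
  url=$(gcloud run services describe "$service" --region "$region" \
    --format 'value(status.url)') || return 1
  # Update only PUBLIC_URL; the keys and seed stay as they are.
  gcloud run services update "$service" --region "$region" \
    --update-env-vars "PUBLIC_URL=$url"
}
```

Run it as `set_public_url agent-battle asia-northeast1`. A service can
have more than one `run.app` URL, so use the same one for `EVENT_URL`.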

WebSocket connections on Cloud Run are capped at 60 minutes; bots
reconnect automatically when that happens (a few seconds of
"bot offline" if it lands mid-run).

## Hosting option C — any Docker host

```bash
WORKSHOP_KEY=devkey ADMIN_KEY=$(openssl rand -hex 16) docker compose up -d
```

Front it with anything that terminates HTTPS and proxies WebSockets
(Caddy, an ALB, a cloudflared *named* tunnel), and set `PUBLIC_URL` to
the resulting address.
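
With Caddy this can be a single command. A minimal sketch, assuming a
hypothetical `serve_https` wrapper, a compose file that publishes the
server's port on the host, a DNS record pointing at this machine, and
ports 80/443 reachable from outside.

```bash
# Hypothetical wrapper: serve_https DOMAIN
# Caddy obtains a certificate for DOMAIN and proxies HTTP and WebSocket
# traffic to the event server (assumed to be published on localhost).
serve_https() {
  caddy reverse-proxy --from "$1" --to "localhost:${PORT:-8888}"
}
```

For example, `serve_https event.example.com` (placeholder domain) pairs
with `PUBLIC_URL=https://event.example.com`.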

## Hosting option D — no cloud account at all (fallback)

`../host.sh` runs this server on the current machine behind a
cloudflared **quick tunnel**. It works, but the URL changes whenever the
tunnel dies and restarts, which is the failure mode this architecture
exists to avoid. Use it for practice or as a day-of emergency fallback.
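
To see why the URL is unstable, here is a rough sketch of the quick-tunnel
step (not the contents of `host.sh`). The helper names are hypothetical,
and it assumes cloudflared logs the random `trycloudflare.com` hostname it
is assigned at startup.

```bash
# Hypothetical helper: start a quick tunnel in the background, logging to $1.
start_quick_tunnel() {
  cloudflared tunnel --url "http://localhost:${PORT:-8888}" > "$1" 2>&1 &
}

# Hypothetical helper: print the first assigned tunnel URL found in log $1,
# skipping the api.trycloudflare.com endpoint if it appears.
tunnel_url() {
  grep -oE 'https://[a-z0-9-]+\.trycloudflare\.com' "$1" \
    | grep -v '//api\.' | head -n 1
}
```

Run `start_quick_tunnel tunnel.log`, wait a few seconds, then
`tunnel_url tunnel.log`. Each start yields a new hostname, so `PUBLIC_URL`
and every participant's `EVENT_URL` have to be updated after a restart.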

## Presenter ops (during the event)

Everything is in the web admin panel. Open `<EVENT_URL>/admin` and sign
in with `ADMIN_KEY`:

- **Open window** at GO (scores only count while the window is open)
- **Close window** to freeze the board for the prize ceremony
- **Reset board** between cohorts/sessions
- **Download backup** before anything risky; **Restore** if needed
- **Connected bots** table shows which bots are actually up, live

Nothing during an event requires shell access or a redeploy.

## Local dev

```bash
cd event && npm install && node server.mjs
# cast view:    http://localhost:8888
# admin panel:  http://localhost:8888/admin   (no keys set = open access)
# server.mjs holds this terminal; run the tests from event/ in another one:
node test/smoke.mjs   # full API/relay/MCP test suite
```
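
When scripting a start-up, it helps to block until the server answers.
A sketch, assuming a hypothetical `wait_healthy` helper and that
`/healthz` returns a success status once the server is up.

```bash
# Hypothetical helper: wait_healthy BASE_URL [TRIES]
# Polls /healthz about once per second; fails after TRIES attempts (default 30).
wait_healthy() {
  local base="${1%/}" tries="${2:-30}"
  while [ "$tries" -gt 0 ]; do
    # -f makes curl exit non-zero on HTTP 4xx/5xx responses.
    curl -fs -o /dev/null --max-time 2 "$base/healthz" && return 0
    tries=$((tries - 1))
    sleep 1
  done
  echo "no healthy response from $base/healthz" >&2
  return 1
}
```

Locally: `node server.mjs & wait_healthy http://localhost:8888`. The same
call against the event's public URL works as a post-deploy check.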

## Scale

A single small instance comfortably handles a 100-participant event:
each bot holds one WebSocket, tool calls are small JSON messages
(~1-10/min per running agent), and browsers poll the cast view every 2-10 s.
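
A back-of-envelope upper bound using the busy end of those ranges. The
browser count is an assumption (one open cast view per participant), and
each poll is counted as one request; this is an estimate, not a benchmark.

```bash
bots=100            # one WebSocket each
calls_per_min=10    # busy end of ~1-10/min per agent
browsers=100        # assumption: every participant keeps the cast view open
poll_seconds=2      # fast end of the 2-10 s range

# Integer division, rounded up.
tool_rps=$(( (bots * calls_per_min + 59) / 60 ))
poll_rps=$(( (browsers + poll_seconds - 1) / poll_seconds ))

echo "tool calls/s: $tool_rps"                 # tool calls/s: 17
echo "polls/s: $poll_rps"                      # polls/s: 50
echo "total/s: $(( tool_rps + poll_rps ))"     # total/s: 67
```

Under these assumptions, browser polling outweighs tool-call traffic.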
